# Extend: Go Further

Finished early? Want to keep building after the workshop? This directory has recipes for extending the repo with your own components.

Everything here builds on the guided demo and breakouts. There are no new concepts: each recipe applies patterns you've already seen.

---

## Recipes

| What you want to do | Start here |
|---|---|
| Add a new tool to the shared library | [`add-a-tool.md`](./add-a-tool.md) |
| Add a new sub-agent to the shared library | [`add-a-subagent.md`](./add-a-subagent.md) |
| Create a sixth breakout for your own use case | [`add-a-breakout.md`](./add-a-breakout.md) |
| Swap mock JSON for a real API call | [`connect-a-real-api.md`](./connect-a-real-api.md) |
| Get machine-readable JSON output instead of prose | [`structured-output.md`](./structured-output.md) |
| Get ideas for what to build | [`ideas.md`](./ideas.md) |

---

## Quick start: new breakout in 5 minutes

```bash
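# Run from the repo root. Copy the template into a new breakout directory:
cp -r extend/_template 02-breakouts/my-agent
# Edit 02-breakouts/my-agent/config.py: pick tools, write a prompt
# Add your mock JSON files to 02-breakouts/my-agent/data/
# Launch the breakout by its directory name:
./workshop breakout my-agent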
```

See [`add-a-breakout.md`](./add-a-breakout.md) for the detailed version.
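
One thing to watch in the quick start: if `02-breakouts/my-agent` already exists, `cp -r` copies the template *inside* it (as `my-agent/_template`) instead of creating a fresh breakout. Here is a minimal sketch of a guard for that case. `new_breakout` is a hypothetical helper, not a `./workshop` command, and it assumes you run it from the repo root.

```bash
# Hypothetical helper (not part of ./workshop). Assumes the repo root is the cwd.
new_breakout() {
  local name="${1:-}"
  local src="extend/_template"
  local dest="02-breakouts/$name"

  # Require a breakout name.
  if [ -z "$name" ]; then
    echo "usage: new_breakout <name>" >&2
    return 1
  fi

  # Refuse to copy onto an existing path, which would nest the template inside it.
  if [ -e "$dest" ]; then
    echo "$dest already exists; pick another name" >&2
    return 1
  fi

  cp -r "$src" "$dest" || return 1

  echo "created $dest"
}
```

Paste it into your shell, run `new_breakout my-agent` in place of the `cp` step, then edit `config.py` and launch with `./workshop breakout my-agent` as usual.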

---

## Reference cards

Keep [`../docs/CHEATSHEET.md`](../docs/CHEATSHEET.md) open while you build: it has every SDK pattern on one page.
