# Add a New Breakout

You want an agent for a use case that isn't chief-of-staff, customer-support, SRE, or account intelligence. Here's the full process.

---

## 1. Copy the template

```bash
cp -r extend/_template 02-breakouts/my-agent
```

You now have the three files every breakout needs (`config.py`, `run.py`, and `README.md`), plus an empty `data/` directory.
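
If you want to confirm the copy landed where you expected, here's a minimal sketch. The `missing_entries` helper is hypothetical (not part of the repo), and it assumes you run it from the repo root.

```python
from pathlib import Path

# The entries every breakout needs; True marks a directory, False a file.
REQUIRED = {"config.py": False, "run.py": False, "README.md": False, "data": True}


def missing_entries(breakout_dir):
    """Hypothetical helper: list required entries that are absent or the wrong type."""
    root = Path(breakout_dir)
    missing = []
    for name, is_dir in REQUIRED.items():
        path = root / name
        present = path.is_dir() if is_dir else path.is_file()
        if not present:
            missing.append(name)
    return missing


# Assumption: the current directory is the repo root.
print(missing_entries("02-breakouts/my-agent"))
```

An empty list means the layout is complete. If entries show up as missing, check whether `my-agent/` already existed: in that case `cp -r` nests the copy at `my-agent/_template/`.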

---

## 2. Design the scenario

Before writing any config, decide:

- **What's the agent's job?** One sentence. "Triages incoming support tickets." "Prepares account briefings before renewal calls." "Diagnoses production incidents."
- **What data does it need?** What would a human doing this job have open on their screen?
- **What's the interesting judgment call?** Every good breakout has a scenario where the *obvious* move is wrong and a well-prompted agent catches it. This is the thing attendees iterate toward.

Write this down in your README before touching the config.

---

## 3. Create mock data

Drop JSON files into `data/` that match the tool categories you'll use. See `02-breakouts/freeform/data/README.md` for the expected shapes.

Fastest path: copy data from the breakout closest to yours and edit.

```bash
cp 02-breakouts/customer-support/data/*.json 02-breakouts/my-agent/data/
```

Then tailor the content to your scenario. Make sure the **edge case** is encoded in the data. For example, if "account looks healthy but sponsor left" is your judgment test, the sponsor's departure needs to be findable in the interaction history.
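
One way to check that the clue is really in the data is to search every string value for it. This is a minimal sketch: both helpers are hypothetical, and the sample record's fields (`account`, `interactions`, `note`) are made up for illustration, not the repo's actual data shapes.

```python
import json
from pathlib import Path


def find_text(node, needle, path="$"):
    """Hypothetical helper: yield paths of string values containing needle (case-insensitive)."""
    if isinstance(node, dict):
        for key, value in node.items():
            yield from find_text(value, needle, f"{path}.{key}")
    elif isinstance(node, list):
        for index, value in enumerate(node):
            yield from find_text(value, needle, f"{path}[{index}]")
    elif isinstance(node, str) and needle.lower() in node.lower():
        yield path


def search_data_dir(data_dir, needle):
    """Hypothetical helper: return (filename, path) pairs for every match in data_dir/*.json."""
    hits = []
    for file in sorted(Path(data_dir).glob("*.json")):
        # json.loads raises on malformed files, which also catches editing mistakes.
        document = json.loads(file.read_text(encoding="utf-8"))
        hits.extend((file.name, p) for p in find_text(document, needle))
    return hits


# Made-up record: healthy on the surface, with the clue buried in the history.
sample = {
    "account": {"health": "green"},
    "interactions": [
        {"note": "Quarterly review went well."},
        {"note": "Auto-reply: our sponsor has left the company."},
    ],
}
print(list(find_text(sample, "left the company")))  # ['$.interactions[1].note']
```

Against your own files, call `search_data_dir("02-breakouts/my-agent/data", "left the company")`. If it comes back empty, check whether the clue is worded differently or missing entirely.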

---

## 4. Write the starting config

In `config.py`, fill in:

```python
AGENT_NAME = "My Agent"

TOOL_CATEGORIES = [
    "knowledge",  # pick from COMPONENTS.md
]

SUBAGENTS = [
    "researcher",
]

SYSTEM_PROMPT = """You are a ..."""

DEFAULT_TASK = "The test prompt attendees will run first"
```

The starting config should **work** out of the box (it runs and produces plausible output) but be **intentionally imperfect**. Leave attendees room to improve it, for example by adding a sub-agent or adjusting the system prompt.
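
Here's a sketch of what "works, but imperfect" might look like for the "healthy account, sponsor left" scenario. The agent name, prompt, and task are hypothetical; check `COMPONENTS.md` for what your scenario actually needs.

```python
# Hypothetical example values, not a config that ships with the repo.
AGENT_NAME = "Renewal Briefer"

TOOL_CATEGORIES = [
    "knowledge",  # pick from COMPONENTS.md
]

SUBAGENTS = [
    "researcher",
]

# Deliberate gap: the prompt points at account health but never asks the agent
# to read the interaction history, where the edge case is hidden.
SYSTEM_PROMPT = """You are an account analyst who prepares briefings before renewal calls.
Summarize the account's health and recommend next steps."""

DEFAULT_TASK = "Prepare a renewal briefing for the account in the mock data."
```

The gap is a single omission that attendees can close themselves, such as adding "Review the interaction history for stakeholder changes" to the prompt.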

---

## 5. Write the README

Structure:

- One-paragraph description of what the agent does
- **The scenario:** what's in the mock data and what the setup is
- **How to run:** `./workshop breakout my-agent`
- **What to tinker with:** specific things to try (add a particular sub-agent, make a particular prompt change)
- **Good test prompts:** 3-5 prompts that exercise different parts of the scenario
- **The edge case to watch:** the judgment test, and what a lazy agent does vs. a well-prompted one

Look at `02-breakouts/customer-support/README.md` or `02-breakouts/account-intelligence/README.md` for the voice and depth.
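
The structure above can be sketched as a skeleton generator. The `readme_skeleton` helper is hypothetical, and using a `##` heading per section is an assumption; match whatever the existing breakout READMEs do.

```python
def readme_skeleton(slug, description):
    """Hypothetical helper: build README text with one section per item in the structure."""
    sections = [
        ("The scenario", "TODO: what's in the mock data and what the setup is."),
        ("How to run", f"`./workshop breakout {slug}`"),
        ("What to tinker with", "TODO: specific things to try."),
        ("Good test prompts", "TODO: 3-5 prompts."),
        ("The edge case to watch", "TODO: lazy agent vs. well-prompted agent."),
    ]
    parts = [f"# {slug}", description]
    for title, body in sections:
        parts.append(f"## {title}")  # assumption: level-2 headings
        parts.append(body)
    # Blank lines between parts keep the Markdown blocks separate.
    return "\n\n".join(parts) + "\n"


print(readme_skeleton("my-agent", "Prepares account briefings before renewal calls."))
```

It prints rather than writes, so it won't overwrite the scenario notes already in your README.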

---

## 6. Add to the breakout index

Edit `02-breakouts/README.md` and add a row to the "Pick a breakout" table.
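
Editing by hand is fine. If you'd rather script it, here's a minimal sketch that appends a row to the first table after a given heading. The `add_table_row` helper is hypothetical, and it assumes every table row starts with `|` and no header cell contains an escaped pipe.

```python
def add_table_row(markdown, heading, cells):
    """Hypothetical helper: append a row to the first pipe table after `heading`."""
    lines = markdown.splitlines()
    start = next((i for i, line in enumerate(lines) if heading in line), None)
    if start is None:
        raise ValueError(f"heading not found: {heading}")
    first = next(
        (i for i in range(start + 1, len(lines)) if lines[i].startswith("|")), None
    )
    if first is None:
        raise ValueError("no table found after heading")

    # Walk to the last consecutive table line.
    last = first
    while last + 1 < len(lines) and lines[last + 1].startswith("|"):
        last += 1

    # The new row should have as many cells as the header row.
    columns = len(lines[first].strip().strip("|").split("|"))
    if len(cells) != columns:
        raise ValueError(f"expected {columns} cells, got {len(cells)}")

    lines.insert(last + 1, "| " + " | ".join(cells) + " |")
    return "\n".join(lines) + "\n"
```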

---

## 7. Test it

```bash
./workshop breakout my-agent
```

Run through all your test prompts. Does the starting config work? Can you make it better by following your own "what to tinker with" suggestions?

If you can't improve on the starting config yourself, neither can attendees. Iterate until there's a clear path from "okay output" to "good output."
