# Add a Sub-agent to the Shared Library

You want a specialist that's not in the existing six. Here's how to add one.

---

## 1. Open the library

`02-breakouts/_shared/subagent_library.py`

All sub-agents live in a single dict, `SUBAGENT_CATALOG`, which maps each sub-agent's name to an `AgentDefinition`.

---

## 2. Write your sub-agent

Add an entry to `SUBAGENT_CATALOG`:

```python
SUBAGENT_CATALOG: dict[str, AgentDefinition] = {
    # ... existing entries ...
    "translator": AgentDefinition(
        description=(
            "Translates text between languages. Use when you need to "
            "present content in a different language than the source."
        ),
        prompt=(
            "You are a professional translator. You will receive text "
            "and a target language. Produce an accurate, natural-sounding "
            "translation. Preserve tone and register. If a term doesn't "
            "translate cleanly, use the closest equivalent and note it "
            "in brackets."
        ),
        tools=[],  # translator works from the prompt, no tools needed
        model="haiku",
    ),
}
```

**Key fields:**
- `description`: tells the *main agent* when to delegate to this sub-agent. Write it from the orchestrator's perspective.
- `prompt`: the sub-agent's system prompt. Address the *sub-agent* directly ("You are a...").
- `tools`: the list of `mcp__category__tool` names this sub-agent can use. Use the `_tools_for(...)` helper to grant whole categories.
- `model`: usually `"haiku"` for sub-agents (fast, cheap). Only bump to `"sonnet"` or `"opus"` if the sub-agent needs heavy reasoning.
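
The translator needs no tools, so here's a minimal sketch of how the `mcp__category__tool` naming might play out for a sub-agent that does. `TOOL_REGISTRY` and `tools_for` are this example's own helpers, and the tool names are placeholders; the real `_tools_for(...)` may take different arguments, so check its definition.

```python
# Example registry: category name -> placeholder tool names in that category.
TOOL_REGISTRY: dict[str, list[str]] = {
    "knowledge": ["tool_a", "tool_b"],
    "memory": ["tool_c", "tool_d"],
}


def tools_for(*categories: str) -> list[str]:
    """Stand-in for `_tools_for`: expand categories to full tool names."""
    return [
        f"mcp__{category}__{tool}"
        for category in categories
        for tool in TOOL_REGISTRY[category]
    ]


# Option 1: name a single tool by hand.
one_tool = ["mcp__knowledge__tool_a"]

# Option 2: grant every tool in a category.
whole_category = tools_for("knowledge")
print(whole_category)  # ['mcp__knowledge__tool_a', 'mcp__knowledge__tool_b']
```

Either list has the shape `tools=` expects. Listing names by hand keeps the sub-agent's access narrow, while a category helper like this one also picks up any tool added to the category later.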

---

## 3. Declare tool dependencies (optional)

If your sub-agent needs certain tool categories to be useful, list them in `SUBAGENT_REQUIRES`:

```python
SUBAGENT_REQUIRES: dict[str, list[str]] = {
    # ... existing entries ...
    "translator": [],  # no tool deps, works from the prompt alone
}
```

If someone enables your sub-agent without the categories you list here, the runner prints a warning. It's non-fatal, just a heads-up.
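
A rough sketch of that kind of check, not the runner's actual code: it compares each sub-agent's required categories against the enabled ones and prints instead of raising. `missing_categories` and the warning text are this example's own.

```python
SUBAGENT_REQUIRES: dict[str, list[str]] = {
    "researcher": ["knowledge"],  # researcher needs `knowledge` at minimum
    "translator": [],
}


def missing_categories(
    subagents: list[str], enabled: set[str]
) -> dict[str, list[str]]:
    """Hypothetical helper: map each sub-agent to its required-but-disabled categories."""
    missing: dict[str, list[str]] = {}
    for name in subagents:
        # Declaring dependencies is optional, so an absent entry means no requirements.
        gaps = [c for c in SUBAGENT_REQUIRES.get(name, []) if c not in enabled]
        if gaps:
            missing[name] = gaps
    return missing


# Only "memory" is enabled, so "researcher" is flagged and "translator" is not.
report = missing_categories(["researcher", "translator"], {"memory"})
for name, gaps in report.items():
    # Illustrative wording; printing (not raising) keeps the check non-fatal.
    print(f"warning: {name} expects tool categories {gaps}")
```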

---

## 4. Use it

In any breakout's `config.py`:

```python
SUBAGENTS = ["researcher", "translator"]
```

Re-run the breakout. The main agent can now pick `translator` when it calls the `Task` tool.
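
To see how the strings in `SUBAGENTS` match the catalog keys, here's a minimal sketch that looks each name up in `SUBAGENT_CATALOG`. The `AgentDefinition` dataclass is a stand-in with only the four fields used in this guide, and `select_subagents` and the placeholder entries are this example's own.

```python
from dataclasses import dataclass


@dataclass
class AgentDefinition:
    """Stand-in for the real class, limited to the fields used in this guide."""

    description: str
    prompt: str
    tools: list[str]
    model: str


# Placeholder entries; the real descriptions and prompts are longer.
SUBAGENT_CATALOG: dict[str, AgentDefinition] = {
    "researcher": AgentDefinition("Researches topics.", "You are a researcher.", [], "haiku"),
    "translator": AgentDefinition("Translates text.", "You are a translator.", [], "haiku"),
}


def select_subagents(names: list[str]) -> dict[str, AgentDefinition]:
    """Hypothetical helper: return the catalog entries for the configured names."""
    return {name: SUBAGENT_CATALOG[name] for name in names}


SUBAGENTS = ["researcher", "translator"]
agents = select_subagents(SUBAGENTS)
print(list(agents))  # ['researcher', 'translator']
```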

---

## Design tip

Sub-agents work best with **focused, single-responsibility** roles. "Researcher" and "fact-checker" are good. "Assistant that does everything" is bad: that's just another main agent.

Ask yourself: what would you delegate to a specialist *employee* rather than do yourself? That's the sub-agent boundary.
