# Add a Tool to the Shared Library

You want a capability that's not in the existing 19 tools. Here's how to add one.

---

## 1. Open the library

`02-breakouts/_shared/tool_library.py`

Each tool category is a block: its `@tool` functions, then a `create_sdk_mcp_server()` call, plus an entry in `TOOL_CATALOG` at the bottom of the file.

---

## 2. Write your tool function

Find the category that fits (or start a new block). Add a `@tool`-decorated async function:

```python
@tool(
    "send_slack_message",
    "Send a message to a Slack channel. Use for notifications and alerts. "
    "Returns confirmation, does not wait for replies.",
    {"channel": str, "message": str},
)
async def send_slack_message(args: dict) -> dict:
    channel = args.get("channel", "")
    message = args.get("message", "")

    # For the workshop: mock it. In production: call the Slack API here.
    return _text_result(
        f"[MOCK] Would have posted to #{channel}:\n{message}"
    )
```

**Key rules:**
- Must be `async def`
- Must take a single `dict` arg (the SDK passes tool inputs this way)
- Must return `{"content": [{"type": "text", "text": "..."}]}` (use the `_text_result` helper)
- The three decorator args are the name, the description (guides the model on when to call the tool), and the schema (a dict mapping each parameter name to a Python type)

---

## 3. Register it

If adding to an **existing category**, add your function to that category's server and update `TOOL_CATALOG`:

```python
# Add to the server's tools list:
knowledge_server = create_sdk_mcp_server(
    name="knowledge", version="1.0.0",
    tools=[search_knowledge_base, read_document, send_slack_message],  # ← added
)

# Add to the catalog's tool names list:
TOOL_CATALOG = {
    "knowledge": (
        knowledge_server,
        [
            "mcp__knowledge__search_knowledge_base",
            "mcp__knowledge__read_document",
            "mcp__knowledge__send_slack_message",  # ← added
        ],
    ),
    # ... other categories unchanged
}
```

If adding a **new category**:

```python
notifications_server = create_sdk_mcp_server(
    name="notifications", version="1.0.0",
    tools=[send_slack_message],
)

TOOL_CATALOG = {
    # ... existing categories unchanged
    "notifications": (
        notifications_server,
        ["mcp__notifications__send_slack_message"],
    ),
}
```

Tool names follow the convention `mcp__<category>__<tool_name>`. The `<category>` is the dict key you use in `TOOL_CATALOG`, and `<tool_name>` is the name you pass as the first argument to `@tool`.
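
It's easy to mistype the prefix or paste a name under the wrong category. A minimal sketch of a sanity check, assuming each catalog entry is a `(server, tool_names)` tuple like the ones in this step. `misnamed_tools` is a hypothetical helper, not part of the library, and `None` stands in for the server objects.

```python
def misnamed_tools(catalog: dict) -> list:
    """Hypothetical helper: return names whose prefix doesn't match their catalog key."""
    bad = []
    for category, (_server, names) in catalog.items():
        prefix = f"mcp__{category}__"
        bad.extend(name for name in names if not name.startswith(prefix))
    return bad


# Example catalog; None is a placeholder for the real server objects.
example_catalog = {
    "knowledge": (None, ["mcp__knowledge__read_document"]),
    # Deliberate typo: "notification" instead of "notifications".
    "notifications": (None, ["mcp__notification__send_slack_message"]),
}

print(misnamed_tools(example_catalog))
# ['mcp__notification__send_slack_message']
```

This only checks the prefix; it does not confirm that `<tool_name>` matches a tool on the server.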

---

## 4. Use it

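In any breakout's `config.py`, list the category that holds your tool (`"notifications"` is only valid if you registered it as a new category):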

```python
TOOL_CATEGORIES = ["knowledge", "notifications"]
```

Re-run the breakout. Your tool is live.
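
If the tool doesn't show up, it helps to check `TOOL_CATEGORIES` against `TOOL_CATALOG`. A minimal sketch that collects the server and tool names for each listed category. `resolve_categories` is a hypothetical helper, and the strings stand in for real server objects.

```python
def resolve_categories(categories: list, catalog: dict) -> tuple:
    """Hypothetical helper: collect the servers and tool names for the chosen categories."""
    servers, tool_names = {}, []
    for category in categories:
        if category not in catalog:
            raise KeyError(f"Unknown tool category: {category}")
        server, names = catalog[category]
        servers[category] = server  # keyed by category, matching the mcp__<category>__ prefix
        tool_names.extend(names)
    return servers, tool_names


# Placeholder strings stand in for the objects from create_sdk_mcp_server().
TOOL_CATALOG = {
    "knowledge": ("knowledge_server", ["mcp__knowledge__read_document"]),
    "notifications": ("notifications_server", ["mcp__notifications__send_slack_message"]),
}
TOOL_CATEGORIES = ["knowledge", "notifications"]

servers, tool_names = resolve_categories(TOOL_CATEGORIES, TOOL_CATALOG)
print(tool_names)
# ['mcp__knowledge__read_document', 'mcp__notifications__send_slack_message']
```

Check that the tool's category is in `TOOL_CATEGORIES` (step 4) and its name is in that category's catalog entry (step 3).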

---

## Reference

The simplest tool in `tool_library.py` is `list_memories`, with two lines of logic. The most complex is `query_metrics`, at about 30 lines including mock data generation. Your tool will likely land somewhere in between.
