# Connect a Real API

The workshop tools are all backed by mock JSON. Here's how to swap one for a real integration.

---

## The contract stays the same

This is the whole point: your `@tool` function has a fixed contract. The model doesn't know or care whether the implementation reads JSON or hits an API. Swap the body, keep the signature.

**Before (mock):**

```python
@tool(
    "search_knowledge_base",
    "Search the internal knowledge base for articles matching a query.",
    {"query": str},
)
async def search_knowledge_base(args: dict) -> dict:
    kb = _load("knowledge_base.json")  # ← static JSON
    query = args.get("query", "").lower()
    matches = [a for a in kb if query in a.get("title", "").lower()]
    return _text_result(f"Found {len(matches)} article(s): ...")
```

**After (real API):**

```python
import os

import httpx

@tool(
    "search_knowledge_base",
    "Search the internal knowledge base for articles matching a query.",
    {"query": str},
)
async def search_knowledge_base(args: dict) -> dict:
    query = args.get("query", "")
    async with httpx.AsyncClient() as client:
        resp = await client.get(
            "https://your-kb.example.com/api/search",
            params={"q": query},
            headers={"Authorization": f"Bearer {os.environ['KB_API_KEY']}"},
        )
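        results = resp.json()  # parse the response body into Python objects
    # format_results is a helper you write for your API's response shape
    return _text_result(format_results(results))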
```

Same name, same description, same schema. The agent calls the tool exactly as before; only the data source changes.
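
The real version leans on `format_results`, which depends on what your API returns. Here's a minimal sketch, assuming a response shaped like `{"articles": [{"title": ..., "snippet": ...}]}`. That shape, the `limit` parameter, and the 200-character cutoff are all assumptions, so adjust them to match your service.

```python
def format_results(results: dict, limit: int = 5) -> str:
    """Turn a KB search response into compact text for the model."""
    # Assumed (hypothetical) shape: {"articles": [{"title": ..., "snippet": ...}]}
    articles = results.get("articles", [])
    if not articles:
        return "Found 0 article(s). Try a broader query."

    lines = [f"Found {len(articles)} article(s):"]
    for article in articles[:limit]:
        title = article.get("title", "(untitled)")
        snippet = article.get("snippet", "")[:200]  # cap each entry's length
        lines.append(f"- {title}: {snippet}")

    # Tell the model when results were cut off so it can narrow the query
    if len(articles) > limit:
        lines.append(f"({len(articles) - limit} more not shown)")
    return "\n".join(lines)
```

Keeping the mock's "Found N article(s)" wording means the model sees familiar output, and the cap keeps a large response from flooding the context.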

---

## Practical tips

**Use async HTTP.** Reach for `httpx.AsyncClient`, not `requests`. The `@tool` handler is `async def` for a reason: a synchronous call blocks the event loop, and nothing else runs until it returns.
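
If a vendor only ships a synchronous client, one way to stay off the event loop is to run the call in a worker thread with `asyncio.to_thread` (Python 3.9+). In this sketch, `legacy_search` is a hypothetical stand-in for that blocking call, and `search` and `search_both` are illustrative names.

```python
import asyncio
import time


def legacy_search(query: str) -> list:
    # Hypothetical blocking SDK call; sleep simulates network latency
    time.sleep(0.1)
    return [f"result for {query}"]


async def search(query: str) -> list:
    # Runs legacy_search in a worker thread, leaving the event loop free
    return await asyncio.to_thread(legacy_search, query)


async def search_both() -> list:
    # The two calls overlap; gather returns results in argument order
    return await asyncio.gather(search("vpn"), search("sso"))
```

Inside a tool handler, you'd `await search(query)` the same way you'd await an `httpx` call.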

**Handle failures gracefully.** Real APIs time out, rate-limit you, and return 500s. Return a helpful error in the `text` field instead of raising: the agent can work with "search failed, try again", but it crashes on an uncaught exception.

```python
try:
    resp = await client.get(...)
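    resp.raise_for_status()  # turns an error status (e.g. 429, 500) into an exception
except httpx.HTTPError as e:  # covers timeouts, connection errors, and bad statuses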
    return _text_result(f"Search failed: {e}. Try a different query.")
```
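
`httpx.HTTPError` won't catch everything: a malformed JSON body or a missing key raises a different exception. One option is a catch-all wrapper as a backstop. This is a sketch under assumptions: `guarded` and `timeout_s` are hypothetical names, and the `_text_result` shown here is a guess at the workshop helper's shape, so use the real one.

```python
import asyncio
import functools


def _text_result(text: str) -> dict:
    # Assumed shape; replace with the workshop's own helper
    return {"content": [{"type": "text", "text": text}]}


def guarded(timeout_s: float = 10.0):
    """Hypothetical decorator: turn timeouts and exceptions into text results."""
    def decorate(handler):
        @functools.wraps(handler)
        async def wrapper(args: dict) -> dict:
            try:
                # Cancels the handler if it runs longer than timeout_s
                return await asyncio.wait_for(handler(args), timeout_s)
            except asyncio.TimeoutError:
                return _text_result(f"{handler.__name__} timed out. Try again.")
            except Exception as e:
                # Report only the exception type, not its message
                return _text_result(f"{handler.__name__} failed: {type(e).__name__}.")
        return wrapper
    return decorate


@guarded(timeout_s=1.0)
async def broken_tool(args: dict) -> dict:
    return _text_result(args["missing"])  # raises KeyError when the key is absent
```

Put `@guarded(...)` directly above the `async def` and below `@tool(...)`, so it wraps the handler itself. Keep specific `except` clauses inside the handler where you can give the model a better hint.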

**Keep secrets in `.env`.** Add your new key next to `ANTHROPIC_API_KEY`:

```
ANTHROPIC_API_KEY=sk-ant-...
KB_API_KEY=your-kb-key
```

Then read it with `os.environ["KB_API_KEY"]`. The `load_dotenv()` call in `agent_base.py` loads everything in `.env` into the environment.
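
A bare `os.environ[...]` lookup inside the handler raises `KeyError` only when the tool first runs. A small check at startup can surface the problem earlier. The `require_env` helper here is hypothetical, and it assumes `load_dotenv()` has already run.

```python
import os


def require_env(name: str) -> str:
    """Hypothetical helper: return an env var or fail with a clear message."""
    value = os.environ.get(name, "").strip()
    if not value:  # treats unset and blank values the same way
        raise RuntimeError(f"{name} is not set. Add it to .env.")
    return value
```

Call `require_env("KB_API_KEY")` once before starting the agent, so a missing key stops the run up front instead of mid-conversation.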

**Start narrow.** Swap one tool, verify it works, then expand. Don't rewrite all 19 tools at once.
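
One way to go tool by tool is a per-tool switch, so you can flip back to the mock while debugging. This is only a sketch: the `REAL_TOOLS` variable, `use_real`, `search_backend`, and both backend functions are hypothetical names, and the backends return placeholder data.

```python
import asyncio
import os


def use_real(tool_name: str) -> bool:
    # Hypothetical env var, e.g. REAL_TOOLS=search_knowledge_base,get_ticket
    enabled = os.environ.get("REAL_TOOLS", "").split(",")
    return tool_name in {name.strip() for name in enabled}


async def _mock_search(query: str) -> list:
    return [{"title": f"mock: {query}"}]  # stand-in for the JSON lookup


async def _real_search(query: str) -> list:
    return [{"title": f"real: {query}"}]  # stand-in for the HTTP call


async def search_backend(query: str) -> list:
    # Both backends return the same shape, so the handler stays unchanged
    backend = _real_search if use_real("search_knowledge_base") else _mock_search
    return await backend(query)


if __name__ == "__main__":
    print(asyncio.run(search_backend("vpn")))
```

The handler awaits `search_backend(query)` either way, and adding a tool name to `.env` is the only step needed to go live.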

---

## Which tools to swap first

| Tool | Real integration |
|---|---|
| `search_knowledge_base` | Notion API, Confluence API, internal wiki search |
| `lookup_customer` | Salesforce, HubSpot, your CRM |
| `get_ticket` | Zendesk, Linear, Jira |
| `get_calendar` | Google Calendar API, Microsoft Graph |
| `query_metrics` | Datadog, Grafana, CloudWatch |
| `send_slack_message` *(if you added it)* | Slack Web API |
