# Agent Ideas

Stuck on what to build? Here are one-line starting points. The first group maps to tool categories you already have; the second needs one new tool per agent.

---

## Works with the existing tool library

| Agent | Job | Tool categories | Sub-agents |
|---|---|---|---|
| **Onboarding buddy** | Help new hires find docs, people, and next steps | `knowledge`, `schedule`, `memory` | `researcher` |
| **Deal desk** | Review contract terms against standard policy, flag deviations | `knowledge`, `support` | `verifier`, `classifier` |
| **QBR prep** | Pull account data and the playbook, then draft the quarterly business review (QBR) narrative | `support`, `knowledge`, `memory` | `researcher`, `writer` |
| **Internal help desk** | Route employee questions to the relevant internal docs | `knowledge`, `memory` | `classifier`, `researcher` |
| **Release notes writer** | Read the changelog, write human-readable notes | `code`, `knowledge` | `summarizer`, `writer` |
| **Runbook auditor** | Check runbooks against recent incidents, flag the stale ones | `ops`, `knowledge` | `verifier` |
| **Meeting debrief** | Turn rough meeting notes into action items and follow-up emails | `knowledge`, `schedule` | `summarizer`, `writer` |
| **Escalation router** | Look at a ticket, decide which team/person owns it | `support`, `knowledge` | `classifier` |
| **Postmortem assistant** | Given an incident, draft the postmortem skeleton | `ops`, `knowledge`, `memory` | `researcher`, `writer` |
| **Vendor review** | Evaluate a vendor proposal against internal criteria | `knowledge` | `verifier`, `classifier` |
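
Each row boils down to a job, a set of tool categories, and a set of sub-agents. Here is a minimal sketch of checking whether an idea fits what already exists. The category and sub-agent names come from the toolbox listed in `02-breakouts/README.md`; `AgentIdea`, `missing_pieces`, and the `notify` category are hypothetical names for illustration, not this project's API.

```python
from dataclasses import dataclass

# Names copied from the toolbox in 02-breakouts/README.md.
TOOL_CATEGORIES = {"knowledge", "schedule", "memory", "support", "code", "ops"}
SUB_AGENTS = {"researcher", "verifier", "classifier", "writer", "summarizer", "procedure_runner"}


@dataclass(frozen=True)
class AgentIdea:
    """Hypothetical shape for one table row."""

    name: str
    job: str
    tools: tuple[str, ...]
    sub_agents: tuple[str, ...]


def missing_pieces(idea: AgentIdea) -> list[str]:
    """Return the tool categories and sub-agents the idea needs that are not available."""
    unknown_tools = set(idea.tools) - TOOL_CATEGORIES
    unknown_subs = set(idea.sub_agents) - SUB_AGENTS
    return sorted(unknown_tools | unknown_subs)


deal_desk = AgentIdea(
    name="Deal desk",
    job="Review contract terms against standard policy, flag deviations",
    tools=("knowledge", "support"),
    sub_agents=("verifier", "classifier"),
)

# "notify" is a made-up category standing in for a capability you lack.
sentry = AgentIdea(
    name="Alerting sentry",
    job="Send an alert when something looks wrong",
    tools=("ops", "notify"),
    sub_agents=("classifier",),
)

print(missing_pieces(deal_desk))  # []
print(missing_pieces(sentry))  # ['notify']
```

An empty list means the idea can be assembled from existing parts; anything else names what you have to add first.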

---

## Needs a new tool (see `add-a-tool.md`)

| Agent | Missing capability |
|---|---|
| **Alerting sentry** | Needs a `send_notification` tool (Slack, PagerDuty) |
| **Data quality monitor** | Needs a `run_query` tool (SQL against your warehouse) |
| **Code reviewer** | Needs a `get_pr_diff` tool (GitHub API) |
| **Spend analyzer** | Needs a `get_cloud_costs` tool (AWS Cost Explorer, GCP Billing) |
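
To give a sense of the work involved, here is a rough sketch of the core of `run_query`, with SQLite standing in for your warehouse. The signature, the `max_rows` cap, the return shape, and the `orders` table are all assumptions; `add-a-tool.md` covers the actual steps for adding a tool.

```python
import sqlite3


def run_query(conn: sqlite3.Connection, sql: str, max_rows: int = 100) -> dict:
    """Run one read-only SQL statement. Signature and return shape are assumptions."""
    # Re-enabled on every call, so SQLite rejects writes to the database.
    conn.execute("PRAGMA query_only = ON")
    try:
        cursor = conn.execute(sql)
        # Fetch one extra row to detect whether the result was cut off.
        rows = cursor.fetchmany(max_rows + 1)
    except (sqlite3.Error, sqlite3.Warning) as exc:
        # Return the error as data so the agent can read it and retry.
        return {"error": str(exc)}
    columns = [col[0] for col in cursor.description or []]
    return {
        "columns": columns,
        "rows": rows[:max_rows],
        "truncated": len(rows) > max_rows,
    }


# Hypothetical table with one missing email, standing in for warehouse data.
conn = sqlite3.connect(":memory:", isolation_level=None)
conn.executescript(
    "CREATE TABLE orders (id INTEGER, email TEXT);"
    "INSERT INTO orders VALUES (1, 'a@example.com'), (2, NULL);"
)

result = run_query(conn, "SELECT COUNT(*) AS missing FROM orders WHERE email IS NULL")
print(result)  # {'columns': ['missing'], 'rows': [(1,)], 'truncated': False}
```

The row cap keeps a large result from flooding the agent's context. Against a real warehouse, enforce read-only access with the credentials you hand the tool rather than relying on a session setting.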

---

## The meta-question

The best agent to build is one where:

1. **A human currently does this job** (so you know what good output looks like)
2. **The data exists** (in a doc, a database, or an API: somewhere the tools can reach)
3. **There's a judgment call** (not just retrieval: the agent has to weigh evidence and decide something)

If your idea hits all three, build it.
