# Get Structured JSON Output

The breakout agents return prose. That's great for humans reading a terminal, less great for piping into a downstream system. Here's how to make an agent return validated JSON matching a schema you define.

---

## The concept

The SDK supports **structured outputs**: instead of free text, the model returns JSON that's validated against your schema. If the model's output doesn't match, the SDK tells it to retry — you never see malformed JSON.

This is how you go from "cool demo" to "I can plug this into my pipeline."
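
To make the validate-and-retry idea concrete, here's a minimal sketch of the loop in plain Python. It illustrates the concept only and is not the SDK's internal code. `validate`, `ask_with_retries`, the two-key "schema", and the limit of three attempts are all hypothetical, and a canned list of replies stands in for the model.

```python
import json
from typing import Callable

# Hypothetical stand-in for a real schema: just two required keys.
REQUIRED_KEYS = {"account_id", "health"}


def validate(text: str) -> dict:
    """Parse text as JSON and check required keys; raise ValueError if invalid."""
    data = json.loads(text)  # JSONDecodeError is a subclass of ValueError
    if not isinstance(data, dict):
        raise ValueError("expected a JSON object")
    missing = REQUIRED_KEYS - set(data)
    if missing:
        raise ValueError(f"missing keys: {sorted(missing)}")
    return data


def ask_with_retries(
    call_model: Callable[[str], str], prompt: str, max_attempts: int = 3
) -> dict:
    """Hypothetical loop: re-prompt with the validation error until a reply passes."""
    current = prompt
    for _ in range(max_attempts):  # assumption: a limit of 3 attempts
        reply = call_model(current)
        try:
            return validate(reply)
        except ValueError as err:
            # Tell the model what was wrong so the next attempt can fix it.
            current = f"{prompt}\n\nYour last reply was invalid ({err}). Return JSON only."
    raise RuntimeError(f"no valid output after {max_attempts} attempts")


# Fake model: answers in prose first, then in valid JSON.
replies = iter(["HEALTH: At-risk", '{"account_id": "A-2201", "health": "at-risk"}'])
result = ask_with_retries(lambda _prompt: next(replies), "Brief me on A-2201")
print(result)
```

The caller gets either a validated object or an explicit failure, never a half-parsed string.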

---

## Define your schema

Use a standard Python dataclass or TypedDict. For the account-intelligence breakout, a briefing might look like:

```python
from dataclasses import dataclass, field

@dataclass
class AccountBriefing:
    account_id: str
    health: str              # "healthy" | "at-risk" | "upsell-opportunity"
    confidence: str          # "high" | "medium" | "low"
    positive_signals: list[str] = field(default_factory=list)
    risk_signals: list[str] = field(default_factory=list)
    recommended_play: str = ""
```
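
If you'd rather work with plain dicts, here's a sketch of the same shape as a TypedDict. It also moves the allowed values for `health` and `confidence` out of comments and into `Literal` types. The names `Health`, `Confidence`, and `AccountBriefingDict` are hypothetical.

```python
from typing import Literal, TypedDict, get_args

# Hypothetical aliases: the allowed values, now visible to type checkers.
Health = Literal["healthy", "at-risk", "upsell-opportunity"]
Confidence = Literal["high", "medium", "low"]


class AccountBriefingDict(TypedDict):
    """Hypothetical TypedDict version of AccountBriefing (all keys required)."""

    account_id: str
    health: Health
    confidence: Confidence
    positive_signals: list[str]
    risk_signals: list[str]
    recommended_play: str


# get_args recovers the allowed values at runtime, e.g. for a JSON Schema "enum".
ALLOWED_HEALTH = list(get_args(Health))
print(ALLOWED_HEALTH)  # ['healthy', 'at-risk', 'upsell-opportunity']
```

Python doesn't enforce these annotations at runtime. They constrain the model only once they end up in the schema that gets validated.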

---

## Wire it into the agent

In your breakout's `config.py`, you'd add the schema to a new field, and `agent_base.py` would pass it to `ClaudeAgentOptions`. Conceptually:

```python
# In config.py
OUTPUT_SCHEMA = AccountBriefing

# In agent_base.py (you'd add this block)
output_schema = getattr(config, "OUTPUT_SCHEMA", None)
if output_schema:
    # SDK API for structured output — check current docs for exact param name
    options_kwargs["output_schema"] = output_schema
```

The exact SDK parameter name may vary by version, and the SDK may expect a JSON Schema dict rather than a Python class. Check the [Python SDK reference](https://platform.claude.com/docs/en/agent-sdk/python) for `ClaudeAgentOptions` and search for "structured" or "schema".
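
Here's a minimal sketch of the wiring, assuming your SDK version wants JSON Schema. The `output_format` key and its `{"type": "json_schema", "schema": ...}` wrapper are assumptions to confirm against the reference. `to_json_schema` and `add_output_schema` are hypothetical helpers, the converter handles only `str` and `list[str]`, and a `SimpleNamespace` stands in for `config.py`.

```python
from dataclasses import MISSING, dataclass, field, fields
from types import SimpleNamespace
from typing import get_type_hints


@dataclass
class AccountBriefing:
    account_id: str
    health: str
    confidence: str
    positive_signals: list[str] = field(default_factory=list)
    risk_signals: list[str] = field(default_factory=list)
    recommended_play: str = ""


def to_json_schema(cls: type) -> dict:
    """Hypothetical helper: map a flat dataclass of str / list[str] to JSON Schema."""
    hints = get_type_hints(cls)
    properties, required = {}, []
    for f in fields(cls):
        tp = hints[f.name]
        if tp is str:
            properties[f.name] = {"type": "string"}
        elif tp == list[str]:
            properties[f.name] = {"type": "array", "items": {"type": "string"}}
        else:
            raise TypeError(f"unsupported type for {f.name}: {tp}")
        # Fields without a default become required properties.
        if f.default is MISSING and f.default_factory is MISSING:
            required.append(f.name)
    return {
        "type": "object",
        "properties": properties,
        "required": required,
        "additionalProperties": False,
    }


def add_output_schema(config, options_kwargs: dict) -> dict:
    """Hypothetical helper: attach the schema only if the config defines one."""
    schema_cls = getattr(config, "OUTPUT_SCHEMA", None)
    if schema_cls is not None:
        # Assumption: key name and wrapper shape. Verify in the SDK reference.
        options_kwargs["output_format"] = {
            "type": "json_schema",
            "schema": to_json_schema(schema_cls),
        }
    return options_kwargs


config = SimpleNamespace(OUTPUT_SCHEMA=AccountBriefing)  # stand-in for config.py
options_kwargs = add_output_schema(config, {})
print(options_kwargs["output_format"]["schema"]["required"])
# ['account_id', 'health', 'confidence']
```

Raising on unsupported types is deliberate: a loud failure at startup beats a schema that silently accepts anything.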

---

## What changes

**Before (prose):**
```
HEALTH: At-risk (despite strong usage)
SIGNALS:
  ✓ Usage up 40% QoQ
  ⚠ Executive sponsor is leaving
...
```

**After (JSON, validated):**
```json
{
  "account_id": "A-2201",
  "health": "at-risk",
  "confidence": "high",
  "positive_signals": ["Usage up 40% QoQ", "88% seat utilization"],
  "risk_signals": ["Executive sponsor departure (Feb 4)"],
  "recommended_play": "Identify new champion before renewal. Move conversation earlier."
}
```

Now you can parse the output (with `json.loads()` if it arrives as a string) and feed it straight into Salesforce, a dashboard, an alert system, or anything else that consumes JSON.
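
As a sketch of the alert case, assuming the result reaches you as a JSON string: load it, rebuild the dataclass, and branch on fields instead of scraping text. `alert_message` and its rule (alert on high-confidence at-risk accounts) are hypothetical.

```python
import json
from dataclasses import dataclass, field
from typing import Optional


@dataclass
class AccountBriefing:
    account_id: str
    health: str
    confidence: str
    positive_signals: list[str] = field(default_factory=list)
    risk_signals: list[str] = field(default_factory=list)
    recommended_play: str = ""


def alert_message(briefing: AccountBriefing) -> Optional[str]:
    """Hypothetical rule: alert only on high-confidence at-risk accounts."""
    if briefing.health == "at-risk" and briefing.confidence == "high":
        risks = "; ".join(briefing.risk_signals)
        return f"{briefing.account_id} at risk: {risks}"
    return None


# Assumption: the agent's output arrives as a JSON string like this one.
raw = """{
  "account_id": "A-2201",
  "health": "at-risk",
  "confidence": "high",
  "risk_signals": ["Executive sponsor departure (Feb 4)"]
}"""

# Keys map onto dataclass fields; omitted optional fields take their defaults.
briefing = AccountBriefing(**json.loads(raw))
print(alert_message(briefing))
# A-2201 at risk: Executive sponsor departure (Feb 4)
```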

---

## Trade-offs

- **Prose is better for human review.** A 200-word briefing with nuance doesn't compress into five fields.
- **JSON is better for automation.** If the output feeds a pipeline, you want structure.

Many production agents support both, through either a `--format json` flag or a separate "export" sub-agent that converts the prose briefing into the structured shape.
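
A minimal sketch of the flag approach: the flag decides whether the schema gets attached for this run. `parse_format`, `schema_for_run`, and the `prose` default are hypothetical, and a `SimpleNamespace` with a placeholder schema stands in for `config.py`.

```python
import argparse
from types import SimpleNamespace


def parse_format(argv: list[str]) -> str:
    """Hypothetical CLI parsing: prose by default, JSON on request."""
    parser = argparse.ArgumentParser()
    parser.add_argument("--format", choices=["prose", "json"], default="prose")
    return parser.parse_args(argv).format


def schema_for_run(config, fmt: str):
    """Hypothetical helper: return the schema to attach, or None for prose."""
    if fmt == "prose":
        return None
    schema = getattr(config, "OUTPUT_SCHEMA", None)
    if schema is None:
        # Fail early rather than send prose to a caller expecting JSON.
        raise SystemExit("--format json requires OUTPUT_SCHEMA in config.py")
    return schema


config = SimpleNamespace(OUTPUT_SCHEMA={"type": "object"})  # placeholder schema
print(schema_for_run(config, parse_format([])))                    # None
print(schema_for_run(config, parse_format(["--format", "json"])))  # {'type': 'object'}
```

In a real entry point you'd pass `sys.argv[1:]` to `parse_format`.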

---

## Try it

1. Pick a breakout where structured output makes sense (account-intelligence is a natural fit for CRM integration)
2. Define a dataclass for the output shape
3. Wire it into `_build_options()` in `agent_base.py`
4. Re-run and compare the JSON output with the earlier prose

The prompt doesn't need to change, because the SDK handles schema adherence automatically. You can still tune it: add "Keep each signal under 10 words" if you want terse list entries.
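
A schema of plain strings checks shape, not word count, so a prompt instruction like that one is a request rather than a guarantee. Here's a small sketch for spot-checking it. `overlong_signals` is a hypothetical helper and the sample briefing is made up.

```python
def overlong_signals(briefing: dict, limit: int = 10) -> list[str]:
    """Hypothetical check: return signals with `limit` or more words."""
    signals = briefing.get("positive_signals", []) + briefing.get("risk_signals", [])
    # split() with no argument counts whitespace-separated words.
    return [s for s in signals if len(s.split()) >= limit]


# Made-up sample: one terse signal, one that ignores the instruction.
sample = {
    "positive_signals": ["Usage up 40% QoQ"],
    "risk_signals": [
        "Executive sponsor is leaving on Feb 4 which puts the renewal at risk"
    ],
}
print(overlong_signals(sample))
```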
